# Changelog

## [1.2.3](https://github.com/anthropics/anthropic-sdk-typescript/compare/aws-sdk-v1.2.2...aws-sdk-v1.2.3) (2026-12-21)

### Chores

* **internal:** share the AWS sign-in code between the AWS and Bedrock clients

## [1.2.2](https://github.com/anthropics/anthropic-sdk-typescript/compare/aws-sdk-v1.2.1...aws-sdk-v1.2.2) (2026-12-16)

### Bug Fixes

* **aws:** don't reuse fallback credentials in place of a named profile's credentials
* **aws:** reuse temporary AWS credentials across requests

  `AnthropicAws` previously looked up AWS credentials for every request, which meant a call to STS, SSO, the container or instance metadata endpoint, or `credential_process` each time. Credentials from the default chain that have an expiry are now kept on the client until five minutes before they expire, and are shared with `withOptions()` copies that use the same profile. They are also dropped after a 401 or 403 response: that request still fails, and the next one looks them up again. Requests that start within ten seconds of a pending lookup wait for it.

  A change to `AWS_PROFILE`, `AWS_ROLE_ARN` or similar variables now takes effect at the next lookup, or on a new client. Keys in `AWS_ACCESS_KEY_ID` and `AWS_SECRET_ACCESS_KEY` are still read for every request, and credentials with no expiry are not kept. To control caching yourself, pass `providerChainResolver`, which is still called for every request.
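
The caching rules above can be sketched as a small state machine. This is a minimal illustration, not the SDK's code: every type and function name is hypothetical.

```typescript
// Hypothetical types; the SDK's internal names and shapes may differ.
interface AwsCredentials {
  accessKeyId: string;
  expiresAt?: number; // epoch milliseconds; absent when there is no expiry
}

interface CacheState {
  cached?: AwsCredentials;
  pendingSince?: number; // when the in-flight lookup started, if any
}

type CacheAction = 'use-cached' | 'wait-for-pending' | 'look-up';

const REFRESH_MARGIN_MS = 5 * 60 * 1000; // stop reusing five minutes before expiry
const PENDING_WINDOW_MS = 10 * 1000; // requests within ten seconds of a pending lookup wait for it

// Decide where a request starting at `now` gets its credentials.
function nextAction(state: CacheState, now: number): CacheAction {
  const expiresAt = state.cached?.expiresAt;
  if (expiresAt !== undefined && now < expiresAt - REFRESH_MARGIN_MS) {
    return 'use-cached';
  }
  if (state.pendingSince !== undefined && now - state.pendingSince <= PENDING_WINDOW_MS) {
    return 'wait-for-pending';
  }
  return 'look-up';
}

// Keep the result of a finished lookup only if it has an expiry.
function afterLookup(credentials: AwsCredentials): CacheState {
  return credentials.expiresAt === undefined ? {} : { cached: credentials };
}

// Drop cached credentials after a 401 or 403 so the next request looks them up again.
function afterResponse(state: CacheState, statusCode: number): CacheState {
  return statusCode === 401 || statusCode === 403 ? { pendingSince: state.pendingSince } : state;
}

const MINUTE = 60 * 1000;
const warm = afterLookup({ accessKeyId: 'EXAMPLE', expiresAt: 60 * MINUTE });
console.log(nextAction(warm, 54 * MINUTE)); // use-cached
console.log(nextAction(warm, 56 * MINUTE)); // look-up
```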


### Chores

* **deps:** update the AWS dependencies of the Bedrock and AWS packages
* **internal:** remove unused dev dependencies

## [1.2.1](https://github.com/anthropics/anthropic-sdk-typescript/compare/aws-sdk-v1.2.0...aws-sdk-v1.2.1) (2026-12-14)

### Chores

* **internal:** tidy tests and tool configs

## [1.2.0](https://github.com/anthropics/anthropic-sdk-typescript/compare/aws-sdk-v1.1.2...aws-sdk-v1.2.0) (2026-12-09)

### Features

* support importing `package.json` from each package

## [1.1.2](https://github.com/anthropics/anthropic-sdk-typescript/compare/aws-sdk-v1.1.1...aws-sdk-v1.1.2) (2026-10-26)

### Chores

* **internal:** type-check the published declarations of every subpackage

## [1.1.1](https://github.com/anthropics/anthropic-sdk-typescript/compare/aws-sdk-v1.1.0...aws-sdk-v1.1.1) (2026-10-23)

### Chores

* **internal:** stop expecting the beta query param in tests

## [1.1.0](https://github.com/anthropics/anthropic-sdk-typescript/compare/aws-sdk-v1.0.0...aws-sdk-v1.1.0) (2026-10-22)

### Features

* **api:** add support for message threads

## [1.0.0](https://github.com/anthropics/anthropic-sdk-typescript/compare/aws-sdk-v0.9.0...aws-sdk-v1.0.0) (2026-10-21)

### ⚠ BREAKING CHANGES

* **api:** add support for new API version 2026-10-21

### Features

* **api:** add support for new API version 2026-10-21

## [0.9.0](https://github.com/anthropics/anthropic-sdk-typescript/compare/aws-sdk-v0.8.0...aws-sdk-v0.9.0) (2026-10-20)

### Features

* **aws:** require `@anthropic-ai/sdk` 0.136.0 or later
* **aws:** throw an `AnthropicError` when `actionURLs` is read on `userProfiles` or `beta.userProfiles`, which the AWS gateway doesn't serve
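
The error is raised when the property is read, not when something on it is called. A minimal sketch of that behavior with a throwing getter; the classes, the helper, and the message text are hypothetical stand-ins, not the SDK's own.

```typescript
// Hypothetical stand-in for the SDK's AnthropicError.
class StandInError extends Error {}

// Hypothetical stand-in for `userProfiles` on the AWS client.
class AwsUserProfiles {
  // Merely reading the property throws.
  get actionURLs(): never {
    throw new StandInError('actionURLs is not served by the AWS gateway'); // assumed wording
  }
}

// Hypothetical helper: returns the error message, or undefined if the read succeeds.
function readFailure(profiles: AwsUserProfiles): string | undefined {
  try {
    void profiles.actionURLs;
    return undefined;
  } catch (err) {
    return err instanceof Error ? err.message : String(err);
  }
}

console.log(readFailure(new AwsUserProfiles()));
```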

## [0.8.0](https://github.com/anthropics/anthropic-sdk-typescript/compare/aws-sdk-v0.7.9...aws-sdk-v0.8.0) (2026-10-14)

### Features

* **api:** add `execution_identity` to Managed Agents agents
* **client:** add native support for OpenTelemetry tracing

  If your app registers a global tracer provider, the SDK will create spans with it after you upgrade, and those spans will be exported with the rest of your traces. Requests will also get trace context headers from the global propagator. To disable this, pass `openTelemetry: false` to the client or set `ANTHROPIC_OPEN_TELEMETRY=false`. Learn more in the [documentation](https://platform.claude.com/docs/en/manage-claude/opentelemetry/sdk).
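
A rough sketch of when spans are created under these rules. The function and its parameters are hypothetical.

```typescript
// Hypothetical subset of the client options; covers only the opt-out value.
interface TelemetryOptions {
  openTelemetry?: false;
}

// Hypothetical helper, not an SDK export.
function createsSpans(
  options: TelemetryOptions,
  env: Record<string, string | undefined>,
  hasGlobalTracerProvider: boolean,
): boolean {
  // Disabled by `openTelemetry: false` or by `ANTHROPIC_OPEN_TELEMETRY=false`.
  const disabled =
    options.openTelemetry === false || env['ANTHROPIC_OPEN_TELEMETRY'] === 'false';
  // Spans are created with the registered global tracer provider.
  return hasGlobalTracerProvider && !disabled;
}

console.log(createsSpans({}, {}, true)); // true
console.log(createsSpans({ openTelemetry: false }, {}, true)); // false
```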


### Chores

* include the license files in the published packages
* **internal:** strip `@internal` declarations from published types

## [0.7.9](https://github.com/anthropics/anthropic-sdk-typescript/compare/aws-sdk-v0.7.8...aws-sdk-v0.7.9) (2026-10-08)

### Chores

* **ci:** check that pull requests update the changelog

## 0.7.8 (2026-10-07)

Full Changelog: [aws-sdk-v0.7.7...aws-sdk-v0.7.8](https://github.com/anthropics/anthropic-sdk-typescript/compare/aws-sdk-v0.7.7...aws-sdk-v0.7.8)

## 0.7.7 (2026-09-30)

Full Changelog: [aws-sdk-v0.7.6...aws-sdk-v0.7.7](https://github.com/anthropics/anthropic-sdk-typescript/compare/aws-sdk-v0.7.6...aws-sdk-v0.7.7)

## 0.7.6 (2026-09-30)

Full Changelog: [aws-sdk-v0.7.5...aws-sdk-v0.7.6](https://github.com/anthropics/anthropic-sdk-typescript/compare/aws-sdk-v0.7.5...aws-sdk-v0.7.6)

## 0.7.5 (2026-09-28)

Full Changelog: [aws-sdk-v0.7.4...aws-sdk-v0.7.5](https://github.com/anthropics/anthropic-sdk-typescript/compare/aws-sdk-v0.7.4...aws-sdk-v0.7.5)

## 0.7.4 (2026-09-22)

Full Changelog: [aws-sdk-v0.7.3...aws-sdk-v0.7.4](https://github.com/anthropics/anthropic-sdk-typescript/compare/aws-sdk-v0.7.3...aws-sdk-v0.7.4)

## 0.7.3 (2026-09-18)

Full Changelog: [aws-sdk-v0.7.2...aws-sdk-v0.7.3](https://github.com/anthropics/anthropic-sdk-typescript/compare/aws-sdk-v0.7.2...aws-sdk-v0.7.3)

### Chores

* **internal:** build the sub-packages with TypeScript 6.0.3 ([8a69ff5](https://github.com/anthropics/anthropic-sdk-typescript/commit/8a69ff594ffeec3f6bd964030086b01ae5354aaf))
* **internal:** switch unit tests from jest to vitest ([788c9c6](https://github.com/anthropics/anthropic-sdk-typescript/commit/788c9c62ba2bd8180ffc7dcebd1cee14cd692d03))

## 0.7.2 (2026-09-15)

Full Changelog: [aws-sdk-v0.7.1...aws-sdk-v0.7.2](https://github.com/anthropics/anthropic-sdk-typescript/compare/aws-sdk-v0.7.1...aws-sdk-v0.7.2)

### Chores

* **internal:** move the sub-packages off ts-node and modernise their tsconfig ([1d7cd91](https://github.com/anthropics/anthropic-sdk-typescript/commit/1d7cd915ab581332085f738d1eb5ed17464004d7))

## 0.7.1 (2026-09-10)

Full Changelog: [aws-sdk-v0.7.0...aws-sdk-v0.7.1](https://github.com/anthropics/anthropic-sdk-typescript/compare/aws-sdk-v0.7.0...aws-sdk-v0.7.1)

## 0.7.0 (2026-09-04)

Full Changelog: [aws-sdk-v0.6.6...aws-sdk-v0.7.0](https://github.com/anthropics/anthropic-sdk-typescript/compare/aws-sdk-v0.6.6...aws-sdk-v0.7.0)

### Features

* **api:** add support for sending a workspace ID on more endpoints ([a11e6f1](https://github.com/anthropics/anthropic-sdk-typescript/commit/a11e6f1d3bb0e12e6369d3611a232a6234e715eb))

## 0.6.6 (2026-08-27)

Full Changelog: [aws-sdk-v0.6.5...aws-sdk-v0.6.6](https://github.com/anthropics/anthropic-sdk-typescript/compare/aws-sdk-v0.6.5...aws-sdk-v0.6.6)

### Bug Fixes

* **aws,bedrock:** prefer env credentials over `AWS_PROFILE` ([#436](https://github.com/anthropics/anthropic-sdk-typescript/issues/436)) ([d1fd5dd](https://github.com/anthropics/anthropic-sdk-typescript/commit/d1fd5ddb7e0e33bc5dc4f87580053aea41c2ae74))
* **aws,bedrock:** sign repeated query keys correctly with SigV4 ([#409](https://github.com/anthropics/anthropic-sdk-typescript/issues/409)) ([6a7e22a](https://github.com/anthropics/anthropic-sdk-typescript/commit/6a7e22a00f947f15eecdfe5ac99d21df2ed0ffea))
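
For context on the signing fix: a SigV4 canonical query string URI-encodes each name and value, sorts the pairs by name, and orders repeated names by value, so every occurrence of a key has to be kept. A minimal sketch of that step with hypothetical helper names, not the code from this release:

```typescript
// Hypothetical helper: percent-encode everything except A-Z a-z 0-9 - _ . ~
function uriEncode(value: string): string {
  return encodeURIComponent(value).replace(
    /[!'()*]/g,
    (c) => '%' + c.charCodeAt(0).toString(16).toUpperCase(),
  );
}

// Hypothetical helper: takes pairs rather than an object so repeated keys survive.
function canonicalQuery(params: Array<[string, string]>): string {
  const compare = (a: string, b: string): number => (a < b ? -1 : a > b ? 1 : 0);
  return params
    .map(([key, value]): [string, string] => [uriEncode(key), uriEncode(value)])
    .sort(([ak, av], [bk, bv]) => compare(ak, bk) || compare(av, bv)) // by name, then value
    .map(([key, value]) => `${key}=${value}`)
    .join('&');
}

console.log(canonicalQuery([['tag', 'b'], ['limit', '10'], ['tag', 'a']])); // limit=10&tag=a&tag=b
```

Collecting the parameters into a plain object instead would keep only one value per key, and the signature would no longer match the query that was sent.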

## 0.6.5 (2026-08-19)

Full Changelog: [aws-sdk-v0.6.4...aws-sdk-v0.6.5](https://github.com/anthropics/anthropic-sdk-typescript/compare/aws-sdk-v0.6.4...aws-sdk-v0.6.5)

### Chores

* **internal:** use a single pnpm workspace lockfile ([#359](https://github.com/anthropics/anthropic-sdk-typescript/issues/359)) ([3c32145](https://github.com/anthropics/anthropic-sdk-typescript/commit/3c32145d2bc4d53888c6c6857c9af216eec95fb9))

## 0.6.4 (2026-08-13)

Full Changelog: [aws-sdk-v0.6.3...aws-sdk-v0.6.4](https://github.com/anthropics/anthropic-sdk-typescript/compare/aws-sdk-v0.6.3...aws-sdk-v0.6.4)

### Chores

* **internal:** empty commit to trigger builds ([#1148](https://github.com/anthropics/anthropic-sdk-typescript/issues/1148)) ([c5c1d5c](https://github.com/anthropics/anthropic-sdk-typescript/commit/c5c1d5c0f84c564dd25ea2a65488ad8b282cb603))
* **internal:** empty commit to trigger builds ([#1148](https://github.com/anthropics/anthropic-sdk-typescript/issues/1148)) ([366ca73](https://github.com/anthropics/anthropic-sdk-typescript/commit/366ca73374e8577b5c8c453ce2344a388e021a68))

## 0.6.3 (2026-08-13)

Full Changelog: [aws-sdk-v0.6.2...aws-sdk-v0.6.3](https://github.com/anthropics/anthropic-sdk-typescript/compare/aws-sdk-v0.6.2...aws-sdk-v0.6.3)

### Chores

* **internal:** empty commit to trigger builds ([#1148](https://github.com/anthropics/anthropic-sdk-typescript/issues/1148)) ([940dab8](https://github.com/anthropics/anthropic-sdk-typescript/commit/940dab810542b38bf73aeae84d6e9ceaf2a44730))

## 0.6.2 (2026-08-07)

Full Changelog: [aws-sdk-v0.6.1...aws-sdk-v0.6.2](https://github.com/anthropics/anthropic-sdk-typescript/compare/aws-sdk-v0.6.1...aws-sdk-v0.6.2)

### Bug Fixes

* **client:** use hardcoded User-Agent strings instead of constructor names ([0b97f04](https://github.com/anthropics/anthropic-sdk-typescript/commit/0b97f04042584d234162a7ff8a5c4b8095ad800e))


### Chores

* **internal/deps:** install tsc-multi from the npm registry ([#265](https://github.com/anthropics/anthropic-sdk-typescript/issues/265)) ([c787f90](https://github.com/anthropics/anthropic-sdk-typescript/commit/c787f9022cf7ba0703bf7399dcb63e491615d2e8))
* **internal/deps:** refresh provider package dev tooling to mirror-available versions ([#268](https://github.com/anthropics/anthropic-sdk-typescript/issues/268)) ([c368b2e](https://github.com/anthropics/anthropic-sdk-typescript/commit/c368b2e6b5e9b406d40e7b69b099ec6679081685))

## 0.6.1 (2026-07-20)

Full Changelog: [aws-sdk-v0.6.0...aws-sdk-v0.6.1](https://github.com/anthropics/anthropic-sdk-typescript/compare/aws-sdk-v0.6.0...aws-sdk-v0.6.1)

### Bug Fixes

* **aws:** preserve AWS options and auth mode across `withOptions()` ([#214](https://github.com/anthropics/anthropic-sdk-typescript/issues/214)) ([3f7665c](https://github.com/anthropics/anthropic-sdk-typescript/commit/3f7665c5419eb80c489546a70da799648e7d5ff2))
* **aws:** remove duplicate `loggerFor` import breaking the build ([#235](https://github.com/anthropics/anthropic-sdk-typescript/issues/235)) ([764004e](https://github.com/anthropics/anthropic-sdk-typescript/commit/764004ed5cabbe254470fc420e374fc4d54a8dba))

## 0.6.0 (2026-06-30)

Full Changelog: [aws-sdk-v0.5.0...aws-sdk-v0.6.0](https://github.com/anthropics/anthropic-sdk-typescript/compare/aws-sdk-v0.5.0...aws-sdk-v0.6.0)

### Features

* **bedrock:** pass client logger to AWS credential provider chain ([#29](https://github.com/anthropics/anthropic-sdk-typescript/issues/29)) ([9563b4b](https://github.com/anthropics/anthropic-sdk-typescript/commit/9563b4bc8ad522f9f2e73781b55f136f24550a86))

## 0.5.0 (2026-06-18)

Full Changelog: [aws-sdk-v0.4.2...aws-sdk-v0.5.0](https://github.com/anthropics/anthropic-sdk-typescript/compare/aws-sdk-v0.4.2...aws-sdk-v0.5.0)

### Features

* **stream:** lazily parse partial tool JSON input ([#99](https://github.com/anthropics/anthropic-sdk-typescript/issues/99)) ([e55ceee](https://github.com/anthropics/anthropic-sdk-typescript/commit/e55ceee5e3053ada96a7fe008b1fd6ebc0e42544))


### Chores

* **tests:** stop using deprecated models ([#98](https://github.com/anthropics/anthropic-sdk-typescript/issues/98)) ([65ae1af](https://github.com/anthropics/anthropic-sdk-typescript/commit/65ae1afee1bb76179c58e1758a48d668e3fcf7b3))

## 0.4.2 (2026-06-09)

Full Changelog: [aws-sdk-v0.4.1...aws-sdk-v0.4.2](https://github.com/anthropics/anthropic-sdk-typescript/compare/aws-sdk-v0.4.1...aws-sdk-v0.4.2)

### Bug Fixes

* **client:** 3p middleware ordering ([#53](https://github.com/anthropics/anthropic-sdk-typescript/issues/53)) ([2a4c339](https://github.com/anthropics/anthropic-sdk-typescript/commit/2a4c339e6887aa2e8e1278c7b22d3732cf64a76c))

## 0.4.1 (2026-06-06)

Full Changelog: [aws-sdk-v0.4.0...aws-sdk-v0.4.1](https://github.com/anthropics/anthropic-sdk-typescript/compare/aws-sdk-v0.4.0...aws-sdk-v0.4.1)

### Bug Fixes

* **client:** run middleware before request signing ([#45](https://github.com/anthropics/anthropic-sdk-typescript/issues/45)) ([95f1a4a](https://github.com/anthropics/anthropic-sdk-typescript/commit/95f1a4a406c95aa31855fa1178fedfcb19978e16))
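
The order matters because a signature only covers the request as it looked at signing time. A minimal sketch with hypothetical types (not the SDK's middleware API) and a toy signer that only records which headers it saw, rather than computing a SigV4 signature:

```typescript
// Hypothetical types; not the SDK's middleware API.
interface OutgoingRequest {
  url: string;
  headers: Record<string, string>;
}
type RequestMiddleware = (request: OutgoingRequest) => OutgoingRequest;

// Toy signer: lists the covered header names instead of computing a signature.
function toySign(request: OutgoingRequest): OutgoingRequest {
  const covered = Object.keys(request.headers)
    .map((header) => header.toLowerCase())
    .sort()
    .join(';');
  return { ...request, headers: { ...request.headers, authorization: `SignedHeaders=${covered}` } };
}

// Run every middleware first, then sign the final request.
function prepare(request: OutgoingRequest, middleware: RequestMiddleware[]): OutgoingRequest {
  return toySign(middleware.reduce((current, step) => step(current), request));
}

// Hypothetical middleware that adds a header.
const addTraceId: RequestMiddleware = (request) => ({
  ...request,
  headers: { ...request.headers, 'x-trace-id': 'abc' },
});

const prepared = prepare({ url: 'https://example.com/', headers: { host: 'example.com' } }, [addTraceId]);
console.log(prepared.headers['authorization']); // SignedHeaders=host;x-trace-id
```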

## 0.4.0 (2026-06-05)

Full Changelog: [aws-sdk-v0.3.1...aws-sdk-v0.4.0](https://github.com/anthropics/anthropic-sdk-typescript/compare/aws-sdk-v0.3.1...aws-sdk-v0.4.0)

### Features

* **api:** mark Claude Opus 4.1 as deprecated ([4ee46f2](https://github.com/anthropics/anthropic-sdk-typescript/commit/4ee46f24cb2a5388027d7efb0b44fcb210ae8b50))
* **client:** add support for middleware ([9b01120](https://github.com/anthropics/anthropic-sdk-typescript/commit/9b011207965540211cefb19d44d758b7942aedab))

## 0.3.1 (2026-05-29)

Full Changelog: [aws-sdk-v0.3.0...aws-sdk-v0.3.1](https://github.com/anthropics/anthropic-sdk-typescript/compare/aws-sdk-v0.3.0...aws-sdk-v0.3.1)

### Chores

* **client:** update lockfiles to declare the correct dependencies on `standardwebhooks` ([5e9b523](https://github.com/anthropics/anthropic-sdk-typescript/commit/5e9b5237e53aefda65637bd11eb0d07f50bbc952))

## 0.3.0 (2026-05-11)

Full Changelog: [aws-sdk-v0.2.5...aws-sdk-v0.3.0](https://github.com/anthropics/anthropic-sdk-typescript/compare/aws-sdk-v0.2.5...aws-sdk-v0.3.0)

### Features

* **aws:** add AWS client for Claude Platform on AWS ([7a31772](https://github.com/anthropics/anthropic-sdk-typescript/commit/7a3177240660ccec6c4631cf02aeeb32ff4ea60a))

## 0.2.5 (2026-04-08)

Full Changelog: [aws-sdk-v0.2.4...aws-sdk-v0.2.5](https://github.com/anthropics/anthropic-sdk-typescript/compare/aws-sdk-v0.2.4...aws-sdk-v0.2.5)

### Chores

* **internal:** version bump ([eb97e85](https://github.com/anthropics/anthropic-sdk-typescript/commit/eb97e8577279fb150582297d2a0924a297185c3c))
* **internal:** version bump ([8ebaf61](https://github.com/anthropics/anthropic-sdk-typescript/commit/8ebaf616d2e5c6aebc153f19a403dde41ab5a9f1))

## 0.2.4 (2026-04-07)

Full Changelog: [aws-sdk-v0.2.3...aws-sdk-v0.2.4](https://github.com/anthropics/anthropic-sdk-typescript/compare/aws-sdk-v0.2.3...aws-sdk-v0.2.4)

### Chores

* **internal:** version bump ([eb97e85](https://github.com/anthropics/anthropic-sdk-typescript/commit/eb97e8577279fb150582297d2a0924a297185c3c))
* **internal:** version bump ([8ebaf61](https://github.com/anthropics/anthropic-sdk-typescript/commit/8ebaf616d2e5c6aebc153f19a403dde41ab5a9f1))

## 0.2.3 (2026-04-07)

Full Changelog: [aws-sdk-v0.2.2...aws-sdk-v0.2.3](https://github.com/anthropics/anthropic-sdk-typescript/compare/aws-sdk-v0.2.2...aws-sdk-v0.2.3)

### Chores

* **internal:** version bump ([eb97e85](https://github.com/anthropics/anthropic-sdk-typescript/commit/eb97e8577279fb150582297d2a0924a297185c3c))
* **internal:** version bump ([8ebaf61](https://github.com/anthropics/anthropic-sdk-typescript/commit/8ebaf616d2e5c6aebc153f19a403dde41ab5a9f1))

## 0.2.2 (2026-04-07)

Full Changelog: [aws-sdk-v0.2.1...aws-sdk-v0.2.2](https://github.com/anthropics/anthropic-sdk-typescript/compare/aws-sdk-v0.2.1...aws-sdk-v0.2.2)

### Chores

* **internal:** version bump ([eb97e85](https://github.com/anthropics/anthropic-sdk-typescript/commit/eb97e8577279fb150582297d2a0924a297185c3c))
* **internal:** version bump ([8ebaf61](https://github.com/anthropics/anthropic-sdk-typescript/commit/8ebaf616d2e5c6aebc153f19a403dde41ab5a9f1))

## 0.2.1 (2026-04-03)

Full Changelog: [aws-sdk-v0.2.0...aws-sdk-v0.2.1](https://github.com/anthropics/anthropic-sdk-typescript/compare/aws-sdk-v0.2.0...aws-sdk-v0.2.1)

### Chores

* **client:** internal updates ([3d64763](https://github.com/anthropics/anthropic-sdk-typescript/commit/3d6476315480508cff8462a5b4523944579dbd32))

## 0.2.0 (2026-04-01)

Full Changelog: [aws-sdk-v0.1.0...aws-sdk-v0.2.0](https://github.com/anthropics/anthropic-sdk-typescript/compare/aws-sdk-v0.1.0...aws-sdk-v0.2.0)

### Features

* prepare aws package ([#782](https://github.com/anthropics/anthropic-sdk-typescript/issues/782)) ([f351d4d](https://github.com/anthropics/anthropic-sdk-typescript/commit/f351d4dfeb57b48bcb126686dc608493813262da))


### Chores

* **internal:** version bump ([eb97e85](https://github.com/anthropics/anthropic-sdk-typescript/commit/eb97e8577279fb150582297d2a0924a297185c3c))
* **internal:** version bump ([8ebaf61](https://github.com/anthropics/anthropic-sdk-typescript/commit/8ebaf616d2e5c6aebc153f19a403dde41ab5a9f1))
